# Claude for Law School Clinics

*Supercharging access to justice through AI-enabled clinical legal education.*

A plugin for law school clinics, where law students supervised by clinical professors provide free legal services to people who can't afford representation. Practice areas include immigration, housing, family law, consumer protection, criminal defense, and civil rights.

**Every output is a draft for student analysis and attorney review, and every draft is marked, gated, and logged. The plugin scaffolds the work; a student reasons through it; a supervising attorney reviews it. Nothing leaves the clinic without going through the supervision model the professor chose at setup.**

## The problem this solves

Clinics are structurally capacity-constrained. A supervising professor manages 5–10 students. Each student carries a handful of cases while juggling classes. Students turn over every semester. Administrative tasks — intake write-up, first drafts, research starting points, status updates — consume hours that could go to advising clients. The result: long waitlists, limited caseloads, people who give up waiting.

This plugin cuts the time spent on everything *around* the lawyering, so the same students and professor can serve more clients, and students spend more of their hours on the analysis and strategy that make clinical education worthwhile.

**It accelerates the non-educational parts. It preserves the analytical work.** That's the design principle.

## Who uses it

| Role | Runs | Gets |
|---|---|---|
| **Supervising professor** | `/cold-start-interview` (once), `/build-guide` (per practice area), `/supervisor-review-queue` (if formal review enabled) | Clinic context configured, student work reviewed |
| **Students** | `/ramp` (start of semester), then `/client-intake`, `/draft`, `/memo`, `/research-start`, `/status`, `/client-letter` | Starting points — never final work product |

## Commands

| Command | What it does | What it doesn't do |
|---|---|---|
| `/cold-start-interview` | **Professor.** One-time clinic config: practice areas, jurisdiction, supervision style, handbook/rules upload | — |
| `/build-guide` | **Professor.** Author a per-practice-area guide: intake questions, pedagogy posture (assist / guide / teach), review gates, cross-plugin checks | Doesn't replace `/cold-start-interview` — this tunes skills for one practice area |
| `/ramp` | **Students.** Semester onboarding: clinic procedures, tool walkthrough, practice exercises | Doesn't replace the professor's orientation |
| `/client-intake` | Structured intake: practice-area templates, cross-area issue spotting, conflict flags, triage | Doesn't decide whether to take the case |
| `/draft [doc]` | Jurisdiction-aware first draft: asylum applications, eviction answers, protective orders, demand letters | Doesn't produce final work product |
| `/memo` | IRAC-scaffolded case analysis with research gaps flagged | Doesn't write the analysis — scaffolds it |
| `/research-start [issue]` | Research roadmap: statutes, case law areas, Westlaw search terms | **Leads, not authoritative citations** — students verify everything |
| `/status [audience]` | Case status summary: client-facing, internal, or court-ready | Doesn't file anything |
| `/client-letter [type]` | Routine correspondence: appointment confirmations, document requests, brief updates | Doesn't give substantive advice; that's `/status client` or a conversation |
| `/deadlines` | Case deadline tracking: add deadlines, cross-case rollup with warnings at 14/7/3/1 days, overdue flags | Doesn't calculate deadlines from triggering events; the student does the math per local rules |
| `/client-comms-log [case]` | Append-only per-case communication log: calls, emails, letters, in-person meetings | Doesn't store substantive legal analysis; communication record only |
| `/semester-handoff` | End-of-semester offboarding — per-case handoff memos for the next cohort | Doesn't close cases; cases closing at semester end get a final `/status internal` memo and are marked closed in the handoff document |
| `/supervisor-review-queue` | **Professor, if formal review enabled.** What's waiting, approve/edit/return | Optional — one of three supervision models |
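
To make the `/deadlines` row concrete, here is a minimal sketch of a cross-case rollup using the 14/7/3/1-day cadence. The `Deadline` fields, function names, label wording, and sample cases are hypothetical, and treating each threshold as a window (5 days left shows the 7-day warning) is an assumption about how the cadence is applied.

```python
from dataclasses import dataclass
from datetime import date
from typing import Optional

WARNING_DAYS = (1, 3, 7, 14)  # the 14/7/3/1 cadence, tightest window first


@dataclass(frozen=True)
class Deadline:
    """Hypothetical record; the real deadlines.yaml fields may differ."""
    case_id: str
    description: str
    due: date  # entered by the student per local rules, never computed here


def warning_label(due: date, today: date) -> Optional[str]:
    """Return the tightest warning that applies, or None if over 14 days out."""
    days_left = (due - today).days
    if days_left < 0:
        return "OVERDUE"
    # Assumption: each threshold is a window, so 5 days left is a 7-day warning.
    for threshold in WARNING_DAYS:
        if days_left <= threshold:
            return f"{threshold}-day warning"
    return None


def rollup(deadlines: list[Deadline], today: date) -> list[str]:
    """List flagged deadlines across all cases, earliest due date first."""
    lines = []
    for item in sorted(deadlines, key=lambda d: d.due):
        label = warning_label(item.due, today)
        if label:
            lines.append(f"{label}: {item.case_id} {item.description} ({item.due})")
    return lines


# Made-up sample data.
sample = [
    Deadline("case-b", "answer due", date(2025, 3, 15)),
    Deadline("case-a", "records request", date(2025, 3, 8)),
    Deadline("case-c", "hearing", date(2025, 4, 30)),
]
print("\n".join(rollup(sample, today=date(2025, 3, 10))))
```

The due date is an input, not a result: the sketch only compares dates the student has already worked out.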

## Ethical and confidentiality preconditions

Before using this plugin with real client matters, confirm with your clinic's supervising attorney and your school's IT / ethics office:

1. **Your Claude account tier and its data retention and training policies.** Team, Enterprise, Work, Education, and individual accounts have different guarantees about retention, training use, and subprocessor handling. Confirm what applies to the clinic's account.
2. **Your client consent and disclosure practices for AI-assisted work** per ABA Formal Opinion 512 (2024), your state bar's AI guidance (if any), and Model Rules 1.1, 1.4, 1.6, and 5.3. Decide whether and how the clinic discloses AI use to clients; document it.
3. **How privileged and confidential material will be handled** — what gets pasted into sessions, where outputs are stored, who has access, how long material is retained, how student turnover affects access.
4. **Whether any of your clinic's practice areas involve heightened confidentiality** (immigration, criminal defense, domestic violence, some family and civil rights matters) that requires additional safeguards. Decide whether the plugin is appropriate for those case types at all.

Do not skip this step. The cold-start interview (`/legal-clinic:cold-start-interview`) captures these decisions as Part 0 before any other configuration.

## Confidence markers

Skills across this plugin flag confidence inline so students and supervising attorneys can see where the scaffold is uncertain and where it is making an assertion. Every marker is a prompt to verify: do not rely on marked text until it has been checked.

- `[AI-ASSISTED DRAFT — requires student analysis and attorney review]` — baseline label applied to every output. Review label, not part of client-facing content; strip before anything goes out.
- `[UNCERTAIN: specific reason]` — the skill is genuinely unsure on this call (minority rule, debatable issue, jurisdiction the skill doesn't know well). Used in memo, intake, status, draft.
- `[VERIFY: claim — check source]` — a claim stated as likely but unverified. Student must confirm before relying — citations, local rule formats, rule statements. Used heavily in research-start, draft, status, memo.
- `[RESEARCH NEEDED: ...]` — memo scaffold marker where a rule statement is a research gap, not a conclusion. The student runs `/research-start` and fills it in.
- `[STUDENT ANALYSIS: ...]` — memo scaffold marker where the application is blank by design. The student's reasoning fills it.
- `[STUDENT CONCLUSION: ...]` — memo scaffold marker where the conclusion is blank by design.
- `[FACT NEEDED: ...]` — draft scaffold marker where a required fact is missing from case notes. Student gets the fact; no guessing.
- `CHECK WITH [PROFESSOR] BEFORE SENDING` / `BEFORE FILING` — supervision-flag label applied in "configurable flags" supervision mode to outputs on flagged topics.

A flag tells you more than the absence of a flag does. An unflagged statement means only that the skill is confident; it does not mean the student or attorney can skip verification. ABA Formal Opinion 512 requires verification regardless.
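
Because the markers follow fixed text patterns, a draft can be scanned for leftovers before it goes out. This is a minimal sketch, not part of the plugin: `unresolved_markers` and the sample draft are hypothetical, and it assumes each marker sits on one line with no nested brackets.

```python
import re

# Bracketed markers listed above, plus the supervision-flag label.
# VERIFY is case-insensitive so [verify] and [verify-pinpoint] tags also match.
# Assumption: markers fit on one line and contain no nested brackets.
MARKER = re.compile(
    r"\[(?:AI-ASSISTED DRAFT|UNCERTAIN|(?i:VERIFY)|RESEARCH NEEDED"
    r"|STUDENT ANALYSIS|STUDENT CONCLUSION|FACT NEEDED)\b[^\]]*\]"
    r"|CHECK WITH .+? BEFORE (?:SENDING|FILING)"
)


def unresolved_markers(text: str) -> list[tuple[int, str]]:
    """Hypothetical helper: return (line number, marker) for each marker left."""
    return [
        (number, match.group(0))
        for number, line in enumerate(text.splitlines(), start=1)
        for match in MARKER.finditer(line)
    ]


# Made-up draft with two markers still in place.
draft = (
    "Dear client,\n"
    "You moved in on [FACT NEEDED: move-in date].\n"
    "CHECK WITH PROFESSOR BEFORE SENDING\n"
)
for number, marker in unresolved_markers(draft):
    print(f"line {number}: {marker}")
```

An empty result shows only that the markers are gone, not that anyone verified the text behind them.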

## Built-in safeguards

Every output from every skill includes:

- **AI-assisted label** — requires student analysis and attorney review
- **Confidence indicators** — `[UNCERTAIN: ...]` where genuinely unsure, rather than guessing
- **Verification prompts** — specific things to fact-check before relying on output
- **Ethical reminders** calibrated to the task

These are designed to reinforce the clinical education model: the student does the thinking, the plugin does the heavy lifting around it.

**Research outputs specifically:** `/research-start` gives leads and frameworks for the student to verify and develop. It explicitly does **not** provide legal citations as authoritative. This is both an ethical safeguard and a pedagogical feature — students still learn to research and use judgment; they just start from a better place.

## Supervision workflow (configurable)

Whether a clinic should use a formal review workflow (student draft → professor review → approved) is a genuinely open question. Some clinics want a hard gate; others find it overly prescriptive for their supervision structure.

The cold-start interview asks the professor to choose:

1. **Formal review queue:** client- or court-bound output waits in a queue until the professor approves it, and every step is logged
2. **Configurable flags, informal review:** certain triggers label output "CHECK WITH PROFESSOR," with no queue mechanism
3. **Lighter-touch:** standard safeguard labels on everything; the professor supervises through the existing clinic structure (case rounds, one-on-ones)

You can change this choice later by editing `~/.claude/plugins/config/claude-for-legal/legal-clinic/CLAUDE.md`. That path is version-independent, so your configuration survives plugin updates.
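
The three models differ in what happens to an output once it is drafted. A rough sketch of that decision, for illustration only: the `Mode` and `Routing` types, the `route` function, and the topic names are hypothetical.

```python
from dataclasses import dataclass
from enum import Enum, auto

BASE_LABEL = "[AI-ASSISTED DRAFT — requires student analysis and attorney review]"


class Mode(Enum):
    """Hypothetical names for the three supervision models."""
    FORMAL_QUEUE = auto()
    FLAGS = auto()
    LIGHT_TOUCH = auto()


@dataclass(frozen=True)
class Routing:
    queued: bool             # held for professor approval
    labels: tuple[str, ...]  # labels attached to the output


def route(mode: Mode, audience: str, topic: str, flagged_topics: set[str]) -> Routing:
    """Decide queueing and labels; audience is 'client', 'internal', or 'court'."""
    labels = [BASE_LABEL]  # every model keeps the baseline label
    if mode is Mode.FORMAL_QUEUE:
        # Only client- or court-bound output waits for approval.
        return Routing(audience in {"client", "court"}, tuple(labels))
    if mode is Mode.FLAGS and topic in flagged_topics:
        labels.append("CHECK WITH PROFESSOR")
    return Routing(False, tuple(labels))


for mode in Mode:
    print(mode.name, route(mode, "court", "asylum", flagged_topics={"asylum"}))
```

Only the formal queue actually holds an output back; the other two models rely on labels and on the clinic's own supervision habits.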

## Semester turnover: the `/ramp` solution

Every semester, clinics rebuild from scratch: new students need weeks to learn procedures, tools, and practice-area basics. `/ramp` is the interactive onboarding. It reads the clinic handbook the professor uploaded at setup and teaches it through low-stakes practice exercises (mock intake, practice draft, research roadmap) before the student touches a real case.

`/ramp --card` generates the one-page student reference card: commands, what Claude can and can't help with, verification habits. Hand it out on day one.

## Framework: ABA Formal Opinion 512 (2024)

Opinion 512 is the ethical framework this plugin operates within. Lawyers may use generative AI but must be competent in the technology, maintain confidentiality, supervise outputs, communicate with clients about AI use where appropriate, and verify outputs before relying on them. The safeguards above (labels, confidence indicators, verification prompts, the explicit non-authority of research outputs) are built for this model.

Clinical professors are among the most thoughtful people in legal education about professional responsibility. The plugin is designed to operate the way they'd want it to.

## Skills

| Skill | Purpose |
|---|---|
| **cold-start-interview** | Professor's one-time setup — practice areas, jurisdiction, supervision style, seed docs |
| **build-guide** | Professor's per-practice-area guide — intake, pedagogy posture (assist/guide/teach), review gates, cross-plugin checks |
| **ramp** | Student semester onboarding — procedures, tools, practice exercises |
| **client-intake** | Practice-area-specific intake with cross-area issue spotting, conflict flags, triage |
| **draft** | First-draft generation from practice-area templates; jurisdiction-aware and explicitly a starting point |
| **memo** | IRAC scaffolding with research gaps flagged; the analysis is the student's |
| **research-start** | Research roadmap of leads, not authorities; students verify and develop them |
| **status** | Audience-aware case summaries — client / internal / court |
| **client-letter** | Routine correspondence from templates |
| **supervisor-review-queue** | Optional formal review workflow — only active if professor chose it |
| **deadlines** | Per-case deadline tracking, cross-case rollup, warning cadence, overdue flags |
| **client-comms-log** | Append-only per-case communication record — calls, emails, letters, in-person |
| **semester-handoff** | End-of-semester offboarding memos; mirror of `/ramp` |

*(Two deprecated skills redirect: `form-generation` to `/draft`, and `plain-language-letters` to `/client-letter` and `/status client`.)*
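
As one example of how these skills fit together, the sketch below plans a `semester-handoff` run using the `handoffs/[YYYY-term]/` layout, which holds one memo per active case. The `Case` type, `plan_handoff`, the term string, and the summary wording are hypothetical.

```python
from dataclasses import dataclass
from pathlib import PurePosixPath


@dataclass(frozen=True)
class Case:
    """Hypothetical record of one case at semester end."""
    case_id: str
    closing: bool  # decided by the clinic; the handoff never closes a case itself


def plan_handoff(term: str, cases: list[Case]) -> tuple[list[str], list[str]]:
    """Return (files to write, summary lines) for one term."""
    folder = PurePosixPath("handoffs") / term
    files = [str(folder / "_summary.md")]
    summary = []
    for case in cases:
        if case.closing:
            # A closing case gets a final /status internal memo and is marked closed.
            summary.append(f"- {case.case_id}: closed (final /status internal memo)")
        else:
            files.append(str(folder / f"{case.case_id}.md"))
            summary.append(f"- {case.case_id}: open, see {case.case_id}.md")
    return files, summary


# Made-up term and cases.
files, summary = plan_handoff(
    "2025-spring", [Case("case-a", closing=False), Case("case-b", closing=True)]
)
print("\n".join(files + summary))
```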

## Connectors and citation verification

**Connect a research tool first; the citation guardrails depend on it.** Without one, every citation is tagged `[verify]` and the reviewer note above each deliverable records that sources weren't verified. The plugin works either way, but it does more of the verification for you when a research tool is connected.

The legal research connectors determine whether a citation arrives traceable to a source or still needs checking from scratch. A citation retrieved through **CourtListener** (Free Law Project's U.S. court opinions and PACER dockets) or **Descrybe** (primary-law search, citation lookup, quoted-language verification) is tagged with its source and can be traced back. A citation from the model's knowledge or from web search is tagged `[verify]` or `[verify-pinpoint]` and should be checked against a primary source before anyone relies on it. The plugin tiers its citations this way so your verification time goes where it matters.
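
The tiering rule can be sketched as a small function of where a citation came from. The function names, the note wording, and the placeholder citations are hypothetical.

```python
RESEARCH_CONNECTORS = {"CourtListener", "Descrybe"}


def tag_citation(cite: str, source: str) -> tuple[str, str]:
    """Hypothetical helper: pair a citation with a tag by provenance."""
    if source in RESEARCH_CONNECTORS:
        return cite, source  # tagged with its source; can be traced back
    # Model knowledge or web search needs a primary-source check.
    # The plugin tags these [verify] or [verify-pinpoint].
    return cite, "[verify]"


def reviewer_note(connected: set[str]) -> str:
    """Hypothetical wording for the note shown above each deliverable."""
    tools = sorted(connected & RESEARCH_CONNECTORS)
    if not tools:
        return "Sources not verified: no research tool connected."
    return f"Research tools connected: {', '.join(tools)}."


# Placeholder names, not real cases.
print(reviewer_note({"Slack", "CourtListener"}))
print(tag_citation("Placeholder A v. B", "CourtListener"))
print(tag_citation("Placeholder C v. D", "web search"))
```

In this sketch, any source that is not a research connector gets `[verify]`, so a provenance gap produces extra checking rather than false confidence.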

## Integrations (open questions)

The plugin ships with these general-purpose connectors in `.mcp.json`:

- **Slack** — search messages, read channels, find discussions
- **Google Drive** — search, read, and fetch documents

Clio is noted as an optional future integration; 120+ law schools use it for case management. For now the plugin relies on file upload. A Clio connector would let `/client-intake` and `/status` pull case data directly.

Which account tier (Team vs. Enterprise) meets the clinic's client confidentiality needs is an open question for each clinic's IT and ethics review. Cowork's desktop architecture processes data locally.

## How it learns

Your practice profile at `~/.claude/plugins/config/claude-for-legal/legal-clinic/CLAUDE.md` isn't static — it improves as you use the plugin. Skills tell you when an output used a default you should tune. You can re-run setup, edit the file directly, or tell a skill to record a new position.

## File structure

```
legal-clinic/
├── .claude-plugin/plugin.json
├── .mcp.json                          # Clio noted as optional
├── CLAUDE.md                          # Professor's clinic config — written by cold-start
├── README.md
├── deadlines.yaml                     # operational deadline ledger
├── skills/                            # each skill is also the slash command /legal-clinic:<skill>
│   ├── cold-start-interview/          # Professor — one-time setup
│   ├── build-guide/                   # Professor — per-practice-area guide
│   ├── ramp/                          # Students — semester onboarding
│   ├── client-intake/
│   │   └── references/intake-templates/
│   ├── draft/
│   ├── memo/
│   ├── research-start/
│   ├── status/
│   ├── client-letter/
│   ├── supervisor-review-queue/       # Professor, if formal review enabled
│   │   └── references/review-queue.yaml
│   ├── deadlines/
│   ├── client-comms-log/
│   ├── semester-handoff/
│   ├── form-generation/               # deprecated → /draft (reference-only)
│   └── plain-language-letters/        # deprecated → /client-letter, /status client (reference-only)
├── handoffs/                          # NEW — per-semester handoff memos
│   └── [YYYY-term]/
│       ├── _summary.md
│       └── [case-id].md
├── client-comms/                      # NEW — per-case communication logs
│   └── [case-id]/
│       └── log.md
└── hooks/hooks.json
```
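
The `client-comms/[case-id]/log.md` path above holds the append-only communication record. A minimal sketch of writing to it, using the entry fields that the `client-comms-log` skill lists; `append_comm`, its Markdown layout, and the sample entry are hypothetical.

```python
import tempfile
from datetime import datetime
from pathlib import Path

CHANNELS = {
    "call", "email", "text", "letter", "in-person",
    "video", "voicemail-left", "voicemail-received",
}
DIRECTIONS = {"in", "out"}


def append_comm(
    root: Path,
    case_id: str,
    when: datetime,
    direction: str,
    channel: str,
    student: str,
    client_side: str,
    duration: str,
    summary: str,
    action_items: list[str],
    follow_up: str = "",
    notes: str = "",
) -> Path:
    """Hypothetical helper: add one entry to client-comms/<case_id>/log.md."""
    if channel not in CHANNELS:
        raise ValueError(f"unknown channel: {channel}")
    if direction not in DIRECTIONS:
        raise ValueError(f"unknown direction: {direction}")
    # Reject IDs that would escape the per-case folder.
    if case_id in {"", ".", ".."} or Path(case_id).name != case_id:
        raise ValueError(f"invalid case id: {case_id}")
    log = root / "client-comms" / case_id / "log.md"
    log.parent.mkdir(parents=True, exist_ok=True)
    lines = [
        f"## {when:%Y-%m-%d %H:%M} — {direction} — {channel}",
        f"**Who (student):** {student}",
        f"**Who (client side):** {client_side}",
        f"**Duration / length:** {duration}",
        "**Summary:**",
        summary,
        "**Action items:**",
        *(f"- {item}" for item in action_items),
        f"**Follow-up due:** {follow_up}",
        "**Notes:**",
        notes,
    ]
    # Mode "a" writes only at the end, so earlier entries are left untouched.
    with log.open("a", encoding="utf-8") as handle:
        handle.write("\n".join(lines) + "\n\n")
    return log


# Demo in a throwaway directory with a made-up entry.
with tempfile.TemporaryDirectory() as tmp:
    path = append_comm(
        Path(tmp),
        "case-a",
        datetime(2025, 3, 10, 14, 30),
        "out",
        "call",
        "Student A",
        "Client A",
        "10 min call",
        "Confirmed appointment. Client will bring the lease.",
        ["Client brings the lease to the appointment"],
        follow_up="2025-03-17",
    )
    print(path.read_text(encoding="utf-8"), end="")
```

Append mode keeps this function from overwriting history, but it does not stop someone from editing the file by hand; that depends on the clinic's access controls.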

## Testing & QA


## Prerequisites

Some features reference external integrations (document management, launch trackers, eDiscovery, case management, regulatory feeds). These are not bundled — if you have an MCP server for one of these in your environment, the relevant features will use it. Without one, the plugin falls back to file upload and manual workflows. Run `/legal-clinicgrations` to see what's available in your environment.
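
The fallback rule can be sketched as a lookup against configured MCP servers. This assumes the config file lists servers under a top-level `mcpServers` key; the server names, the feature-to-server mapping, and both functions are hypothetical.

```python
import json
from pathlib import Path

# Hypothetical mapping from a feature area to server names that could serve it.
FEATURE_SERVERS = {
    "document management": {"google-drive"},
    "case management": {"clio"},
}


def configured_servers(config_path: Path) -> set[str]:
    """Return lowercased server names, or an empty set if the file is missing."""
    if not config_path.exists():
        return set()
    config = json.loads(config_path.read_text(encoding="utf-8"))
    # Assumption: servers are keyed by name under "mcpServers".
    return {name.lower() for name in config.get("mcpServers", {})}


def data_source(feature: str, servers: set[str]) -> str:
    """Use a matching server if one is configured, else fall back to file upload."""
    matches = sorted(FEATURE_SERVERS.get(feature, set()) & servers)
    return matches[0] if matches else "file upload"


servers = configured_servers(Path(".mcp.json"))
for feature in FEATURE_SERVERS:
    print(f"{feature}: {data_source(feature, servers)}")
```

A server appearing in the file means it is configured, not that it is authenticated or reachable.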
